# Claude Plugins — Community

> [!WARNING]
> **This repository is deprecated.** It will be archived and then deleted. Find plugins at [claude.ai/plugins](https://claude.ai/plugins) instead. Plugins you installed from this marketplace may stop loading, so please install them again from there.

Community-contributed plugins for [Claude Cowork](https://claude.com/product/cowork) and [Claude Code](https://claude.com/product/claude-code).

## What this repo is

This repo is a **read-only mirror** of the community plugin marketplace. The `.claude-plugin/marketplace.json` file lists the community plugins available to install and is synced nightly from Anthropic's internal review pipeline.
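
To see which plugins the file lists, a minimal sketch like this one may help. It assumes the file has a top-level `plugins` array whose entries carry a `name` field (check the actual file before relying on that) and that `python3` is installed. The `list_plugins` helper and the sample plugin names are hypothetical.

```bash
# Hypothetical helper: print each plugin name in a marketplace file, one per line.
# Assumption: the JSON has a top-level "plugins" array of objects with a "name" key.
list_plugins() {
  python3 -c '
import json, sys
with open(sys.argv[1]) as f:
    for plugin in json.load(f)["plugins"]:
        print(plugin["name"])
' "$1"
}

# Hypothetical sample data standing in for .claude-plugin/marketplace.json.
sample="$(mktemp)"
cat > "$sample" <<'EOF'
{"plugins": [{"name": "example-linter"}, {"name": "example-notes"}]}
EOF

list_plugins "$sample"
rm -f "$sample"
```

From a clone of this repo, the equivalent call would be `list_plugins .claude-plugin/marketplace.json`.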

Every plugin listed here was submitted via [claude.ai](https://clau.de/plugin-directory-submission), passed automated security scanning, and was approved for distribution.

## Using this marketplace

### Claude Cowork

Install plugins from [claude.com/plugins](https://claude.com/plugins/).

### Claude Code

```bash
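# Register this marketplace with Claude Code
claude plugin marketplace add anthropics/claude-plugins-community
# Install a plugin from it (replace <plugin-name> with the plugin's name)
claude plugin install <plugin-name>@claude-community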
```
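
To install several plugins, one possible approach is to build a `<plugin-name>@claude-community` install command per plugin. This sketch assumes the marketplace has already been added, and it only prints the commands rather than running them. The `install_commands` helper and the plugin names are hypothetical.

```bash
# Hypothetical helper: print one install command per plugin name (dry run).
# Assumption: the marketplace was already registered with "marketplace add".
install_commands() {
  local marketplace="claude-community"
  local plugin
  for plugin in "$@"; do
    printf 'claude plugin install %s@%s\n' "$plugin" "$marketplace"
  done
}

# Hypothetical plugin names; substitute real ones.
install_commands example-linter example-notes
```

Printing first lets you review the list; once it looks right, piping the output to `bash` would run the installs.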

## Submitting a plugin

Submit plugins via **[clau.de/plugin-directory-submission](https://clau.de/plugin-directory-submission)**. Pull requests opened directly against this repo are closed automatically because all changes come from the internal review pipeline.

## Related

- [anthropics/claude-plugins-official](https://github.com/anthropics/claude-plugins-official) — Anthropic-maintained plugins
- [anthropics/knowledge-work-plugins](https://github.com/anthropics/knowledge-work-plugins) — role-specific knowledge-work plugins
